# oc-status/ — weekly OC status-request drafts

Output from `/litigation-legal:oc-status`. Each run writes to a folder named for the run date; the folder holds one markdown file per matter drafted, plus a `_summary.md`.

## Layout

```
oc-status/
├── _README.md                       # this file
└── [YYYY-MM-DD]/
    ├── _summary.md                  # what ran, what was skipped and why
    ├── [slug-1].md                  # one email draft per matter
    ├── [slug-2].md
    └── ...
```
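
Because run folders are named `YYYY-MM-DD`, sorting them by name also sorts them by date. A minimal sketch that uses this to collect the newest run's drafts, assuming the layout above; `latest_drafts`, `RUN_NAME`, and the relative `oc-status` path are hypothetical and not part of the command:

```python
import re
from pathlib import Path
from typing import Dict

# Hypothetical name: matches the [YYYY-MM-DD] run folders only.
RUN_NAME = re.compile(r"\d{4}-\d{2}-\d{2}")


def latest_drafts(root: Path) -> Dict[str, Path]:
    """Hypothetical helper: map each slug to its draft in the newest run."""
    runs = [p for p in root.iterdir() if p.is_dir() and RUN_NAME.fullmatch(p.name)]
    if not runs:
        return {}
    # Zero-padded YYYY-MM-DD names sort chronologically as plain strings.
    newest = max(runs, key=lambda p: p.name)
    # Every markdown file except the summary is one matter's draft.
    return {
        p.stem: p
        for p in sorted(newest.glob("*.md"))
        if p.name != "_summary.md"
    }


# Assumption: run from the directory that contains oc-status/.
root_dir = Path("oc-status")
if root_dir.is_dir():
    for slug, draft in latest_drafts(root_dir).items():
        print(slug, draft)
```

A matter missing from the result was not drafted in that run; `_summary.md` is the place to look for what was skipped and why.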

When the Gmail MCP is authenticated, each email is also created as a draft in the user's Gmail account. The markdown files are the persistent record; the Gmail drafts are the action layer (the copies to review and send).

## Cadence

Weekly (Monday AM) when scheduled. Register the schedule with `/litigation-legal:oc-status --setup-schedule`.

Ad hoc at any time with `/litigation-legal:oc-status` (default filter) or `/litigation-legal:oc-status --slug=[slug]` (one matter).

## Housekeeping

Old dated folders accumulate. Nothing depends on them once OC has responded and the matter history is updated. Feel free to delete folders older than 30 days.
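
A minimal sketch of the 30-day check, assuming a folder's age is read from its `YYYY-MM-DD` name rather than its modification time; `stale_runs`, its parameters, and the relative `oc-status` path are hypothetical:

```python
from datetime import date, datetime
from pathlib import Path
from typing import List


def stale_runs(root: Path, today: date, max_age_days: int = 30) -> List[Path]:
    """Hypothetical helper: list run folders older than max_age_days."""
    stale = []
    for entry in sorted(root.iterdir()):
        if not entry.is_dir():
            continue  # skips _README.md and any other loose files
        try:
            # Assumption: the folder name is the run date.
            run_date = datetime.strptime(entry.name, "%Y-%m-%d").date()
        except ValueError:
            continue  # not a dated run folder, leave it alone
        if (today - run_date).days > max_age_days:
            stale.append(entry)
    return stale


# Assumption: run from the directory that contains oc-status/.
root_dir = Path("oc-status")
if root_dir.is_dir():
    for folder in stale_runs(root_dir, date.today()):
        print(folder)  # lists candidates only; nothing is deleted
```

The sketch lists folders instead of deleting them, since age alone cannot show whether OC has responded or the matter history has been updated.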
